# Deal Desk — starter

This is the app you'll build during the workshop. The UI, the event reducer,
the agent definitions, and the provisioning scripts are done. The route
handlers in `app/api/` are stubbed with TODOs; you'll fill them in
one at a time, watching the app come alive as you go.

If you haven't run setup yet, see the [root README](../README.md#setup).

```bash
bun install && bun dev
# open http://localhost:3000
```

Anything still stubbed shows up as a red error block in the UI (and a 501 in
the dev-server log) naming the TODO to fill in. The errors clear on their own
once a route works: the left and right rails poll their routes, so there's no
need to refresh.

## How the stubs work

Each stubbed route handler already parses the request and ends with
`return stub("TODO n", "...")`, which responds with a 501 and a message the UI
displays. A comment above that line sketches the SDK call. Add your code
between the comment and the stub line; `return stub(...)` becomes unreachable
once your code returns:

```ts
export async function GET() {
  // TODO 1 — list sessions for the left rail.
  //
  //   const page = await client.beta.sessions.list({ limit: 30 });
  //   return Response.json(page.data);

  const page = await client.beta.sessions.list({ limit: 30 });   // ← your code
  return Response.json(page.data);

  return stub("TODO 1", "client.beta.sessions.list()");          // ← now unreachable
}
```

The stream route (TODO 5) is the one exception: the SSE plumbing lives in
`lib/sse.ts` and hands you a `write(event)` callback. You fill in the loop and
delete the placeholder `throw`.

The Managed Agents API surface is documented at
[platform.claude.com/docs/en/managed-agents](https://platform.claude.com/docs/en/managed-agents/quickstart).

## The TODOs

### 1 — list sessions · `app/api/sessions/route.ts`

`client.beta.sessions.list()`. Smallest possible call. The left rail polls
this, so once it works you'll see sessions appear.

### 2 — create a session · `app/api/sessions/route.ts`

`client.beta.sessions.create()`. The "New Session" modal POSTs here. This is
the big one: you'll wire up the agent, the sandboxed environment, memory and
file mounts, and (when MCP is toggled on) the vault for MCP credentials. The
modal toggles map to params:

| Toggle | Param |
| --- | --- |
| Memory on | `resources` includes `{ type: "memory_store", memory_store_id: ids.memoryStore, access: "read_only" }` |
| Files (always) | `resources` includes one entry per file in `ids.files`, e.g. `{ type: "file", file_id, mount_path: "targets/0.csv" }` |
| MCP on | `vault_ids: [ids.vault]` |

The agent is always `ids.agent` (latest version). To enable multiagent, run
`bin/enable-multiagent.sh`, which adds the sub-agent roster as a new agent
version; new sessions pick it up automatically.
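
The toggle table can be sketched as a small pure function. The `resources` and
`vault_ids` shapes come from the table, and `agent` and `environment_id` are
`sessions.create()` params; `buildCreateParams` and the `Toggles` fields are
this sketch's own helper names, and the environment ID is passed in as an
argument.

```ts
interface Ids {
  agent: string;
  memoryStore: string;
  vault: string;
  files: string[];
}

// The helper's own input: which toggles are on.
interface Toggles {
  memory: boolean;
  mcp: boolean;
}

type SessionResource =
  | { type: "file"; file_id: string; mount_path: string }
  | { type: "memory_store"; memory_store_id: string; access: "read_only" };

interface CreateParams {
  agent: string;
  environment_id: string;
  resources: SessionResource[];
  vault_ids?: string[];
}

// Hypothetical helper: maps toggles to sessions.create() params.
function buildCreateParams(
  ids: Ids,
  environmentId: string,
  toggles: Toggles,
): CreateParams {
  // Files are always mounted; the index keeps each path unique.
  const resources = ids.files.map(
    (file_id, i): SessionResource => ({
      type: "file",
      file_id,
      mount_path: `targets/${i}.csv`,
    }),
  );

  if (toggles.memory) {
    resources.push({
      type: "memory_store",
      memory_store_id: ids.memoryStore,
      access: "read_only",
    });
  }

  const params: CreateParams = {
    agent: ids.agent,
    environment_id: environmentId,
    resources,
  };
  // Leave vault_ids off entirely when MCP is disabled.
  if (toggles.mcp) params.vault_ids = [ids.vault];
  return params;
}
```

Keeping the mapping separate from the SDK call lets you log the params and
compare them with the table before creating anything.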

### 3 — send messages and outcomes · `app/api/steer/[id]/route.ts`

`client.beta.sessions.events.send()`. The chat input POSTs here. Build a
`user.message` or a `user.define_outcome` event from the request body and
append it to the session. The first `user.message` flips the session from
`idle` to `running`. A `user.define_outcome` declares what "done" looks like;
the grader then emits `agent.outcome_evaluated` events, which the UI renders as
the graded thesis.
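
A minimal sketch of the branching. Only the two event `type` strings come from
this README; `buildSteerEvent`, the request body shape, and the event fields
(`content`, `description`, `rubric`) are assumptions to verify against the
stub's comment and the API docs.

```ts
// Assumed request body; the real route may use different field names.
type SteerBody =
  | { kind: "message"; text: string }
  | { kind: "outcome"; description: string; rubric: string };

// Every field other than `type` is an assumed event field.
type SteerEvent =
  | { type: "user.message"; content: { type: "text"; text: string }[] }
  | {
      type: "user.define_outcome";
      description: string;
      rubric: { type: "text"; content: string };
    };

// Hypothetical helper: picks the event type from the request body.
function buildSteerEvent(body: SteerBody): SteerEvent {
  if (body.kind === "message") {
    return { type: "user.message", content: [{ type: "text", text: body.text }] };
  }
  return {
    type: "user.define_outcome",
    description: body.description,
    rubric: { type: "text", content: body.rubric },
  };
}
```

Assuming `send()` takes the session id and an `events` array, the call would
look like `client.beta.sessions.events.send(id, { events: [buildSteerEvent(body)] })`.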

### 4 — retrieve a session · `app/api/session/[id]/route.ts`

`client.beta.sessions.retrieve(id)`. The right rail polls this for status,
agent config, tools, and outcome evaluations. After TODO 3, you can watch the
session you just messaged flip to `running`.
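
One possible shape for the handler body, with the sessions client passed in so
the sketch runs on its own. `SessionReader`, `retrieveSession`, the `error`
field, and a numeric `status` on thrown errors are assumptions.

```ts
// Hypothetical slice of client.beta.sessions; only what this route needs.
interface SessionReader {
  retrieve(id: string): Promise<unknown>;
}

async function retrieveSession(sessions: SessionReader, id: string): Promise<Response> {
  try {
    return Response.json(await sessions.retrieve(id));
  } catch (err) {
    // Assumes API errors carry an HTTP `status`; anything else becomes a 500.
    const status = (err as { status?: number } | null)?.status ?? 500;
    return Response.json({ error: String(err) }, { status });
  }
}
```

Passing the upstream status through means a poll for a missing session shows
up as the API's own error code rather than a generic 500.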

### 5 — bridge the event stream · `app/api/stream/[id]/route.ts`

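`client.beta.sessions.events.list()` + `.stream()`. The chat panel opens an
`EventSource` here. `lib/sse.ts` handles the SSE protocol and dedup; you write
the loop. Open the live tail first, backfill from history, write `READY`, then
tail. The order matters: opening the stream before listing means an event
emitted during the backfill can't fall between the two, and dedup drops any
event that appears in both. Sub-agent thread tabs (and their per-thread
streams) show up for free once this works; they have the same shape, as you can
see in `stream/[id]/thread/[threadId]`.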
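
The four steps can be sketched as follows, assuming `stream()` resolves to an
async iterable once the connection is open and `list()` can be iterated with
`for await`. `EventsApi`, `bridgeEvents`, the event fields, and the value of
`READY` are stand-ins; use the `READY` and `write` the starter gives you.

```ts
// Assumed minimal event shape.
interface SessionEvent {
  id: string;
  type: string;
}

// Hypothetical slice of client.beta.sessions.events.
interface EventsApi {
  stream(id: string): Promise<AsyncIterable<SessionEvent>>;
  list(id: string): AsyncIterable<SessionEvent>;
}

// Stand-in for the starter's READY marker.
const READY: SessionEvent = { id: "ready", type: "ready" };

async function bridgeEvents(
  events: EventsApi,
  id: string,
  write: (event: SessionEvent) => void,
): Promise<void> {
  // 1. Open the live tail before reading any history.
  const live = await events.stream(id);
  // 2. Backfill everything that already happened.
  for await (const event of events.list(id)) write(event);
  // 3. Signal that the backfill is finished.
  write(READY);
  // 4. Tail. Overlap with step 2 is expected; dedup happens behind write().
  for await (const event of live) write(event);
}
```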

### 6 — confirm gated tool calls · `app/api/confirm/[id]/route.ts`

`client.beta.sessions.events.send()` again, this time with a
`user.tool_confirmation` event. Tools with an `always_ask` permission policy
pause the run and surface Allow / Deny buttons; this route sends the user's
choice back to resolve the pending call.
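
A minimal sketch of turning a button click into the event. The `type` string
comes from this README; `buildConfirmation` and the `tool_use_id` and `result`
fields are assumptions to check against the stub's comment and the API docs.

```ts
interface ToolConfirmation {
  type: "user.tool_confirmation";
  tool_use_id: string; // assumed field: identifies the paused tool call
  result: "allow" | "deny"; // assumed field and values
}

// Hypothetical helper: maps the Allow / Deny choice to an event.
function buildConfirmation(toolUseId: string, allowed: boolean): ToolConfirmation {
  return {
    type: "user.tool_confirmation",
    tool_use_id: toolUseId,
    result: allowed ? "allow" : "deny",
  };
}
```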

### 7 — delete a session · `app/api/session/[id]/route.ts`

`client.beta.sessions.delete(id)`. The Delete button (with a confirm step)
calls this.
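
A minimal sketch, with the sessions client passed in so it runs on its own.
`SessionDeleter`, `deleteSession`, and the `{ ok: true }` response body are
assumptions; the UI may expect a different body.

```ts
// Hypothetical slice of client.beta.sessions; only what this route needs.
interface SessionDeleter {
  delete(id: string): Promise<unknown>;
}

async function deleteSession(sessions: SessionDeleter, id: string): Promise<Response> {
  // Await the call so the route only reports success after the delete finishes.
  await sessions.delete(id);
  return Response.json({ ok: true }); // assumed response body
}
```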

## Stuck?

Diff your route against the reference:

```bash
diff -u app/api/sessions/route.ts ../solution/app/api/sessions/route.ts
```

## Stretch ideas

- Mid-run steering — send a follow-up `user.message` while the agent is
  running and watch it incorporate the new instruction.
- Pause / resume — `sessions.events.send()` accepts `session.pause` and
  `session.resume` events.
- Scheduled deployments — `client.beta.deployments.create()` with a cron
  schedule re-runs the agent on a cadence; great for a daily portfolio
  re-evaluation.
- Tighten the outcome rubric in `seed/outcomes/outcome-schema.json` and watch
  the grader get pickier.
